# End-to-End Tests for Claude Code SDK

This directory contains end-to-end (e2e) tests that run against the live Claude API to verify real-world functionality.

## Requirements

### API Key (REQUIRED)

These tests require a valid Anthropic API key. They **fail**, rather than skip, if `ANTHROPIC_API_KEY` is not set.

Set your API key before running the tests:

```bash
export ANTHROPIC_API_KEY="your-api-key-here"
```
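
A minimal sketch of how a fail-fast key check can work. The helper name `require_api_key` and its `env` parameter are hypothetical, not taken from this repository; only the variable name and the error text come from this README.

```python
import os


# Hypothetical helper for illustration; the suite's own check may differ.
def require_api_key(env=None):
    """Return the API key, or raise if it is missing or empty."""
    # Default to the real environment; accept a mapping for easier testing.
    env = os.environ if env is None else env
    key = env.get("ANTHROPIC_API_KEY")
    if not key:
        # Raising (instead of skipping) keeps a missing key visible in CI.
        raise RuntimeError("ANTHROPIC_API_KEY environment variable is required")
    return key
```

A fixture such as `api_key` could simply return `require_api_key()`. pytest reports an exception raised during fixture setup as an error, so a run without a key cannot pass silently.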

### Dependencies

Install the development dependencies from the repository root:

```bash
pip install -e ".[dev]"
```

## Running the Tests

### Run all e2e tests

```bash
python -m pytest e2e-tests/ -v
```

### Run only tests marked `e2e`

```bash
python -m pytest e2e-tests/ -v -m e2e
```
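
pytest warns about custom markers that are not registered. As a sketch, assuming the `e2e` marker is not already declared in the project's pytest configuration, one way to register it is a hook in a `conftest.py` file. The file location and the description text are assumptions.

```python
# Assumed location: e2e-tests/conftest.py
def pytest_configure(config):
    """Register the e2e marker so pytest does not warn about it."""
    # The text after the colon is a free-form, illustrative description.
    config.addinivalue_line(
        "markers", "e2e: end-to-end tests that call the live Claude API"
    )
```

Once registered, the marker also appears in the output of `python -m pytest e2e-tests/ --markers`.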

### Run a specific test

```bash
python -m pytest e2e-tests/test_mcp_calculator.py::test_basic_addition -v
```

## Cost Considerations

⚠️ **Important**: These tests make real API calls to Claude, which are billed according to your Anthropic pricing plan.

- Each test typically uses 1-3 API calls
- Tests use simple prompts to minimize token usage
- The complete test suite should cost less than $0.10 to run
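
As a rough sanity check on these figures, the sketch below assumes the suite consists of only the six calculator tests listed in this README and derives the average budget per call. The `estimate_cost` helper is hypothetical, and its token counts and per-million-token prices are left for you to fill in from your own plan.

```python
NUM_TESTS = 6           # assumption: only the six calculator tests
CALLS_PER_TEST = 3      # upper end of the typical 1-3 range
BUDGET_USD = 0.10       # stated ceiling for the whole suite


# Hypothetical helper for illustration.
def estimate_cost(calls, input_tokens, output_tokens, input_price, output_price):
    """Estimate USD cost from per-call token counts and per-million-token prices."""
    per_call = (input_tokens * input_price + output_tokens * output_price) / 1_000_000
    return calls * per_call


total_calls = NUM_TESTS * CALLS_PER_TEST
budget_per_call = BUDGET_USD / total_calls
print(f"{total_calls} calls, ${budget_per_call:.4f} per call")  # 18 calls, $0.0056 per call
```

If `estimate_cost` returns more than `BUDGET_USD` for your model's prices, expect the suite to exceed the stated estimate.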

## Test Coverage

### MCP Calculator Tests (`test_mcp_calculator.py`)

Tests the MCP (Model Context Protocol) integration with calculator tools:

- **test_basic_addition**: Verifies the add tool executes correctly
- **test_division**: Tests division with decimal results
- **test_square_root**: Validates square root calculations
- **test_power**: Tests exponentiation
- **test_multi_step_calculation**: Verifies multiple tools can be used in sequence
- **test_tool_permissions_enforced**: Ensures permission system works correctly

Each test validates that:

1. Tools are actually called (a `ToolUseBlock` is present in the response)
2. The correct tool inputs are provided
3. The expected results are returned
4. The permission system is enforced
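
These four checks can be sketched as a single assertion helper. The dataclasses below are simplified local stand-ins for the SDK's response blocks, and their fields, the `check_tool_call` helper, the `executed` list, and the sample inputs are all assumptions for illustration.

```python
from dataclasses import dataclass
from typing import Any


# Simplified stand-ins (assumed fields), not the SDK's own classes.
@dataclass
class ToolUseBlock:
    name: str
    input: dict[str, Any]


@dataclass
class TextBlock:
    text: str


# Hypothetical helper for illustration.
def check_tool_call(blocks, executed, tool, expected_input, expected_text, allowed_tools):
    """Apply the four checks; `executed` lists the tools whose handlers ran."""
    calls = [b for b in blocks if isinstance(b, ToolUseBlock) and b.name == tool]
    # 1. The tool was called.
    assert calls, f"{tool} was never called"
    # 2. At least one call carried the expected input.
    assert any(c.input == expected_input for c in calls), "unexpected tool input"
    # 3. The expected result appears in the response text.
    text = " ".join(b.text for b in blocks if isinstance(b, TextBlock))
    assert expected_text in text, "expected result not found"
    # 4. Nothing outside the allow list actually ran.
    assert set(executed) <= set(allowed_tools), "a disallowed tool was executed"


# Made-up response used only to exercise the helper.
sample = [ToolUseBlock("mcp__calc__add", {"a": 2, "b": 3}), TextBlock("The sum is 5.")]
check_tool_call(sample, ["mcp__calc__add"], "mcp__calc__add", {"a": 2, "b": 3}, "5", ["mcp__calc__add"])
```

The permission check looks at executed handlers rather than `ToolUseBlock` entries because a tool-use block shows that the model requested a tool, which does not by itself prove the tool was allowed to run.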

## CI/CD Integration

These tests run in GitHub Actions on:

- Pushes to the `main` branch (automatic)
- Manual workflow dispatch

The workflow reads `ANTHROPIC_API_KEY` from GitHub Secrets.

## Troubleshooting

### "ANTHROPIC_API_KEY environment variable is required" error

- Set your API key: `export ANTHROPIC_API_KEY=sk-ant-...`
- The tests do not skip when the key is missing; they require it to run

### Tests timing out

- Check that your API key is valid and has quota available
- Ensure you have network connectivity to `api.anthropic.com`
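
To separate network problems from key or quota problems, a plain TCP check can help. This is a minimal sketch: the `can_connect` helper is hypothetical, and it assumes a direct connection on the standard HTTPS port (443) with no proxy in between.

```python
import socket


# Hypothetical helper; assumes direct access on port 443 with no proxy.
def can_connect(host="api.anthropic.com", port=443, timeout=5.0):
    """Return True if a TCP connection to host:port can be opened."""
    try:
        # The socket is closed as soon as the handshake succeeds.
        with socket.create_connection((host, port), timeout=timeout):
            return True
    except OSError:
        # Covers DNS failures, refused connections, and timeouts.
        return False
```

If `can_connect()` returns `False`, look at DNS, firewall, or proxy settings first. A `True` result only shows that the host is reachable and says nothing about whether the key is valid.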

### Permission denied errors

- Verify that the `allowed_tools` parameter includes every MCP tool the test needs
- Check that tool names match the expected format (e.g., `mcp__calc__add`)
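
Both checks can be sketched in a few lines, assuming names follow the `mcp__<server>__<tool>` pattern that `mcp__calc__add` suggests. The two helpers and the `divide` tool name are hypothetical.

```python
# Hypothetical helpers; the naming pattern is inferred from mcp__calc__add.
def mcp_tool_name(server, tool):
    """Build the fully qualified name of an MCP tool."""
    return f"mcp__{server}__{tool}"


def missing_tools(server, tools, allowed_tools):
    """Return the qualified names that are absent from allowed_tools."""
    names = (mcp_tool_name(server, tool) for tool in tools)
    return [name for name in names if name not in allowed_tools]


# "divide" is an assumed tool name used only for this example.
print(missing_tools("calc", ["add", "divide"], ["mcp__calc__add"]))  # ['mcp__calc__divide']
```

Building the names from one function avoids easy-to-miss typos such as a single underscore in place of a double one.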

## Adding New E2E Tests

When adding new e2e tests:

1. Mark tests with the `@pytest.mark.e2e` decorator
2. Use the `api_key` fixture to ensure the API key is available
3. Keep prompts simple to minimize costs
4. Verify actual tool execution, not just mocked responses
5. Document any special setup requirements in this README